Frequently asked questions
Answers to common questions about Claude Academy: signing in, moving from Skilljar, badges and certificates, courses, and your data.
Sign-in and access
Why can’t I sign in?
Academy signs you in with your Claude account: click “Sign in”, authorize at claude.ai, and you’re back. Two common issues: (1) if you don’t have a Claude account yet, create one first at claude.ai; (2) if you have multiple Claude accounts or organizations, Academy connects to the one you’re signed in to at claude.ai when you authorize. If that’s the wrong one, sign out of claude.ai, sign back in with the account you want, and try again.
Why is Academy a separate site from Claude? Why do I have to sign in again?
Academy lives at its own address, so signing in is a quick one-time authorization: we send you to claude.ai, you approve, and you’re back. Your Academy identity is your Claude account; there’s nothing separate to manage.
I signed in with my company’s SSO, but Academy shows my personal account
Academy links your learning to the Claude account, and the organization inside it, that was active when you authorized. If that was a personal account, your enrollments were recorded there. To get company-attributed learning going forward: sign out of claude.ai, sign back in through your company’s SSO, then re-authorize Academy. Enrollments and progress on the personal account stay there. If that personal account uses the same email address as your company sign-in, you can move those courses to your organization: sign in with your organization, then move them from Your learning or the course’s page. Courses can’t be moved between Claude accounts with different email addresses.
What is Claude Academy? Is it free? Do I need a paid plan or a work account?
Claude Academy is Anthropic’s home for learning, with structured courses and tutorials on AI and Claude. It’s free: you can browse the catalog without signing in at all, and signing in with a free Claude account is what saves your progress and lets you earn completion badges. You don’t need a paid plan, and you don’t need a work account. A personal Claude account works.
Academy says I haven’t been added to my organization yet
That message means your Claude account isn’t attached to your organization’s Academy access yet. It isn’t something you can fix from Academy. Ask your organization’s Claude admin to add you. Once they have, sign out of claude.ai, sign back in, and re-authorize Academy.
Migrating from Skilljar
What’s happening to anthropic.skilljar.com, and when?
Our old course site, anthropic.skilljar.com, closes in early December. After that you won’t be able to sign in, see your history, or download certificates there. Before then, import your history into Claude Academy and save any certificate PDFs you want.
How do I bring my Skilljar progress over to Claude Academy?
Sign in here with a Claude account that uses the same email you used on anthropic.skilljar.com (you can create a free one). Then use the “Import your Skilljar progress” banner on Your learning, or the same option in Settings.
What carries over from Skilljar, and what doesn’t?
Nearly all your courses and all your certificates carry over, and certificates appear here as completion badges with their original dates. Your place inside an unfinished course doesn’t carry over. You can start the course again here, or finish it on the old site at least two days before the site closes. If you finish it there in time, it will show as completed here, even if you’ve already imported.
I used anthropic.skilljar.com, but I don’t see the import banner
The banner appears only when there’s course activity under your Claude account’s email. Activity on the old site can take up to two days to show up. If your emails match and it’s still missing from Your learning and Settings after that, use the support messenger in the corner of the page. If you’ve already imported, the banner doesn’t come back, and your courses are on Your learning.
My Skilljar email is different from my Claude account email. Can you move my history across?
No. The import only works when the two emails match, and we can’t merge history across emails. You can create a free Claude account with your Skilljar email and import there, or pass the course quizzes here to earn the badges again.
I’m leaving my company. Can you transfer my learning to a new email address?
Academy learning is attached to your Claude account rather than an email address, so there’s no transfer option today. If your history is on your personal Claude account, it stays with you when you change jobs. If it’s on a company-managed account you’re losing access to, we can’t move it, because account merging across different emails isn’t supported. We know that’s painful. Completion badges you’ve shared can still be verified at their public links.
My company’s email domain was allowlisted for partner access on Skilljar. Is that automatically enabled on the new platform?
No. If your company is in Anthropic’s partner program, keep using the partner training site, anthropic-partners.skilljar.com. The anthropic.skilljar.com closure doesn’t affect it.
I have two accounts, one on anthropic.skilljar.com and one on anthropic-partners.skilljar.com. Which one migrated? Can you merge them?
Neither moves over on its own, and we can’t merge them. Import your anthropic.skilljar.com history into a Claude account with the same email as that account before the site closes in early December. The closure doesn’t affect your anthropic-partners.skilljar.com account.
I earned certificates on Skilljar. Where do I find them?
Once you import, each one appears on Your learning as a completion badge with its original date, and you can download or share it. You won’t be able to download certificates from the old site after it closes in early December, so save any PDFs you want before then.
Completion badges
Can I change my name on my completion badge?
Yes. Open the badge on Your learning and choose “Edit name”. Badges are issued automatically with your Claude account name when you pass the final required quiz. If we couldn’t fill it in, you’ll type it when you claim the badge. You can change the name any time, and a rename keeps the badge’s public verification link the same, so anywhere you’ve already shared it keeps working.
I finished every lesson. Where’s my completion badge?
Completion badges are earned by passing the course’s quizzes (every lesson quiz, plus the final assessment where the course has one), rather than by finishing the lessons. Check the course page for any quiz you haven’t passed yet; once the last one is passed, your completion badge is issued immediately. Retakes are unlimited, so you can try again right away, unless you’ve reached the daily limit on completion badges. In that case the quiz opens again at midnight US Pacific time.
Can I delete a completion badge?
You can’t delete a completion badge yourself yet. Use the support messenger in the corner of the page, and the support team will delete it for you. Deletion is permanent, and the badge’s shared link stops working. Your course progress stays, so you can claim a new badge later, with a new link.
The course ended with a feedback form and I closed the tab without submitting. Did I lose my completion badge?
No. Your completion badge isn’t tied to the feedback form. Completion badges are issued the moment you pass the final required quiz, before any feedback step. Check Your learning: it should already be there. If it isn’t (this can happen when we couldn’t pre-fill your name), open the course and claim it. Your quiz passes are stored, so nothing is lost.
I didn’t pass the final quiz. Do I retake the whole course or just the quiz? Is there a retry limit or timeout?
Just the quiz. Your lesson progress is kept and any quizzes you’ve already passed stay passed, so you only retake the one you missed. There’s no retry limit; you can retake it immediately, unless you’ve reached the daily limit on completion badges. In that case it opens again at midnight US Pacific time.
Does my completion badge expire? Do I need to re-certify when new Claude versions come out?
Completion badges don’t expire. They record that you completed the course as it existed when you took it, with the issue date shown on the verification page. There’s no required re-certification when new Claude versions ship; if a course is substantially updated, you’re welcome to retake it.
This course updated while I was taking it. What does that mean for my completion badge?
Your work isn’t lost. When we update a course, quizzes you’ve already passed stay passed, and a completion badge you’ve already earned stays valid. A course update never takes one back. If you’re mid-course when an update lands, you may occasionally see new or changed lessons or quizzes to finish before your completion badge is issued, but you never start over. And you don’t need to redo a course you’ve already completed unless we announce otherwise.
How do I download or share my completion badge?
Every completion badge you’ve earned is listed on Your learning, at academy.claude.com. Open a badge there and choose Download PDF to save a copy, or Add to LinkedIn to put it on your profile. Each badge also has a public verification link you can share anywhere. Anyone with the link can confirm it’s genuine. There’s nothing to request from support: if you’ve earned it, it’s already on Your learning.
I’m registered for a Claude certification exam. Is that the same as an Academy completion badge?
No. They’re two different things. Academy completion badges are free and are earned by passing a course’s quizzes on academy.claude.com. The Claude certification exams are a separate paid, proctored program: the exams are delivered by Pearson and the credential is issued through Credly, not by Academy. If your question is about scheduling an exam, exam access, a voucher, or a credential you earned by exam, it belongs to the Pearson/Credly program, which is available only to companies in Anthropic’s partner program through the partner training site. If you’re asking how to download or share a completion badge you earned on academy.claude.com, see “How do I download or share my completion badge?” above. You don’t need to contact support.
Courses and progress
How do I withdraw from a course?
On the course page, choose Withdraw from course. The course leaves your enrolled list, and your progress stays, so if you enroll again later you pick up where you left off.
How many times can I retake a quiz?
As many times as you like. There’s no retake limit. If you’ve reached the daily limit on completion badges, quizzes in courses where you don’t have the badge yet stay closed until midnight US Pacific time. Each attempt is graded fresh, and a previous failed attempt never counts against you.
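If you’re outside the US Pacific time zone, this small Python sketch shows one way to work out when the next Pacific midnight falls for you. It assumes “US Pacific time” means the America/Los_Angeles zone, including daylight saving time. The function name is ours for illustration and isn’t part of Academy.

```python
from datetime import datetime, time, timedelta, timezone
from zoneinfo import ZoneInfo

# Assumption: "US Pacific time" follows America/Los_Angeles (PST or PDT).
PACIFIC = ZoneInfo("America/Los_Angeles")


def next_pacific_midnight(now):
    """Hypothetical helper: return the next Pacific midnight after `now`.

    `now` must be a timezone-aware datetime.
    """
    # Find the current calendar date in the Pacific zone.
    pacific_today = now.astimezone(PACIFIC).date()
    # Midnight at the start of the following Pacific day.
    return datetime.combine(pacific_today + timedelta(days=1), time(0), tzinfo=PACIFIC)


# Show the reopening time in this computer's local time zone.
print(next_pacific_midnight(datetime.now(timezone.utc)).astimezone())
```

Using a named zone rather than a fixed offset matters because Pacific midnight is 08:00 UTC in winter and 07:00 UTC during daylight saving time.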
The course is listed as 4 hours but it took me less. Do I still get the completion badge?
Yes. Listed durations are estimates to help you plan. Completion is based on working through the lessons and passing the quizzes, not on time spent, so finishing faster is fine.
Can I change a video’s speed, or read it instead?
You can change the speed in the video player: open the gear menu and choose a playback speed. Some lesson videos also have a transcript, which you’ll find under the player.
Are the videos available in my language?
Most videos in Claude 101 and AI Fluency: Framework and foundations are dubbed in German, French, Japanese, and Korean. Almost everywhere else, including on Spanish and Chinese pages, the video plays in English. Its transcript, when there is one, is usually translated.
A code sample in a lesson doesn’t run (it uses a deprecated flag). Is this course out of date?
Thanks for catching that. Send the course, lesson, and code sample through the support messenger in the corner of the page, and it goes to the content team. You don’t need to wait for a fix to finish the course.
Personal courses and your organization
Why does a course say “Personal”?
If you took a course while signed in with a personal Claude account, and you’re also a member of a Team or Enterprise organization, that course is marked “Personal”. Personal courses don’t count toward your organization.
Can I move a course to my organization?
Yes. On Your learning, a banner shows how many of your courses count elsewhere and offers to move them. Nothing moves until you confirm. The confirmation lists each course, and you choose which ones to move.
What does my organization see after a move?
People who can view your organization’s reports will see the courses you moved, with your progress and dates. Quiz scores are never shared.
Emails and notifications
I’m getting too many emails from Academy. How do I turn them off?
Academy currently sends only one email: a completion notification when you earn a badge. It’s a transactional record of your credential, so there’s no unsubscribe.
Privacy and data
Will my employer see my progress?
Your employer sees your Academy data only if you enrolled in a course or imported your Skilljar history while signed in with your company’s Claude organization, or later moved a course into it. If you did, your organization’s owners and admins, and members whose role includes the Analytics permission, can see those courses, your email address or Claude account ID, your status, and the dates you enrolled, finished, and earned a badge. They never see quiz scores, attempts, or time spent. Courses that count toward your personal account aren’t visible to any organization.
How do I delete my account? Does this delete my data in Skilljar also?
You can delete your Academy data without deleting your Claude account. Click your avatar in the top right, choose Settings, then choose Delete your Academy data. This permanently removes your enrollments, progress, activity, quiz attempts, and completion badges, and shared badge links stop working. Deleting your Claude account also deletes your Academy data, so save any badges you want to keep first. Deleting your Academy data doesn’t change anything on Skilljar.
What happens to what I type in search?
Academy’s search can match pages to the meaning of your search, not only its keywords. When it does, a line under the search box says “Search finds the most relevant pages for what you’re looking for.” Your search text is then sent as you type to Google Cloud, one of Anthropic’s service providers, and the result is used to rank pages. Anthropic doesn’t log your search text or save it to a database. The search service holds recent searches in memory to answer repeats faster. If you don’t see that line while you search (for example, when you’re signed in and semantic search isn’t available for your organization), your search text isn’t sent to the search service or to Google Cloud, and search matches keywords only. Search also falls back to keywords when the service is unavailable.
Where the search_academy MCP tool ranks by meaning, the searches an AI client makes with it go to Google Cloud regardless of your organization, because the MCP server is unauthenticated. When you ask Claude a question from either the search box or the Ask Claude button in the corner of the page, your question is matched to pages the same way, if semantic search is available for your organization. Anthropic’s service providers are listed at trust.anthropic.com/subprocessors.
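The three cases in this answer can be read as a small decision table. The sketch below is one reading of the text, not Academy’s code: the function, the surface labels, and the parameter names are all hypothetical, and it leaves out the keyword fallback used when the service is unavailable.

```python
def sent_to_google_cloud(surface, *, notice_shown=False,
                         mcp_ranks_by_meaning=False, org_has_semantic=False):
    """Hypothetical helper: does text entered on this surface go to Google Cloud?

    All names here are illustrative assumptions. Service outages are not modeled.
    """
    if surface == "search_box":
        # Depends on whether the notice line appears under the search box.
        return notice_shown
    if surface == "mcp_tool":
        # The organization setting is ignored because the server is unauthenticated.
        return mcp_ranks_by_meaning
    if surface == "ask_claude":
        # Questions follow the organization's semantic search availability.
        return org_has_semantic
    raise ValueError(f"unknown surface: {surface}")


# The MCP tool can send text even when the organization has no semantic search.
print(sent_to_google_cloud("mcp_tool", mcp_ranks_by_meaning=True))  # True
```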
The “Claude in Academy” setting, for organization admins
What does the “Claude in Academy” setting control?
This setting decides whether members of your organization can use the Claude-powered features in Claude Academy (academy.claude.com): asking Claude questions about what they’re learning, and the lesson tools that turn a passage into a diagram or quiz them on it. When it’s off, members don’t see those features. They can still sign in, take courses, and earn badges. For Team and Enterprise plans, the organization’s Primary owner or an Owner can change the setting at any time in Admin settings > Claude Academy.
Does “Claude in Academy” cost extra or affect our usage?
There’s no separate charge. A question asked in Academy counts toward that member’s normal Claude usage, the same as a chat message. If your organization has usage credits turned on, your existing monthly spend limits apply.
Does “Claude in Academy” add or use up seats?
It doesn’t add or use up seats. Members need to already have a seat in your organization to use these features.
Can admins see what members ask Claude in Academy?
Org reports, including the CSV download, show which courses members enrolled in, their status, their email address or Claude account ID, and the dates they enrolled, finished, and earned a badge. They don’t show what members asked Claude.
What happens to the questions members ask Claude in Academy?
Questions and answers aren’t saved to chat history in Academy or Claude, aren’t added to memory, and aren’t used to train models. They’re retained under your organization’s existing data retention settings.
Org reports, for organization admins
Where do I find Org reports, and who can see the report?
Sign in to Academy with the Claude account you use at work, click your avatar in the top right, and choose Org reports. If claude.ai asks you to approve access to reports, approve it. Everyone who is signed in sees the Org reports menu item, but the report opens only for your Claude organization’s Primary owner, Owners, and Admins, and for members whose custom role includes the Analytics permission. Members without access see a message that Org reports aren’t available for their account. If you’re an admin but can’t see your organization’s report, Academy may be connected to a personal account or another organization. To switch accounts, see “I signed in with my company’s SSO, but Academy shows my personal account” above.
Who is included in Org reports?
Current members of your organization, for the courses that count toward it. Each course counts toward the organization the learner was signed in with when the course was first added to their Academy history (by enrolling in it on Academy or by importing their Skilljar history, whichever happened first), unless the learner later moves it. A course first added in another organization doesn’t appear, even if the learner finishes it after joining yours. A course first added on a personal Claude account doesn’t appear either until the learner moves it to your organization. A moved course keeps its original dates.
When someone leaves your organization, their rows disappear from the report, including past completions and badges, and reappear if they rejoin with the same Claude account. If a learner deletes their Academy data or their Claude account, their rows are deleted permanently.
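These inclusion rules can be sketched in a few lines of Python. This is a minimal illustration of the rules as described, not how Academy is implemented: the function names, the organization labels, the dates, and the use of None for a personal account are all assumptions made for the example.

```python
from datetime import date


def counts_toward(additions, moved_to=None):
    """Hypothetical helper: which organization does a course count toward?

    `additions` holds (date, organization) pairs for enrolling or importing.
    Assumption: None stands for a personal account.
    """
    if moved_to is not None:
        return moved_to  # A later move overrides the original attribution.
    # Otherwise the earliest addition decides.
    return min(additions, key=lambda addition: addition[0])[1]


def appears_in_report(org, additions, moved_to=None,
                      is_current_member=True, data_deleted=False):
    """Hypothetical helper: does this course row show in `org`'s report?"""
    if data_deleted or not is_current_member:
        return False
    return counts_toward(additions, moved_to) == org


# Made-up history: enrolled on a personal account, then imported under "org-a".
history = [(date(2025, 1, 10), None), (date(2025, 3, 1), "org-a")]
print(appears_in_report("org-a", history))                    # False
print(appears_in_report("org-a", history, moved_to="org-a"))  # True
```

The sketch checks membership separately from attribution, to reflect the rule that a row disappears when someone leaves and reappears if they rejoin with the same Claude account.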
What’s in the Org reports CSV download?
One row per learner per course, with these columns: claude_account_id, learner_email, course_slug, course_title, state (Enrolled, In progress, Completed, Badge earned, or Withdrawn), enrolled_at, completed_at, and badge_issued_at. Times are in UTC. Some rows have an empty learner_email; claude_account_id still identifies them. If a learner’s badge is deleted, their row shows Completed with an empty badge_issued_at until they claim a new badge.
The download includes every row that matches the Learners table’s search, course, and status filters, not just the page on screen, so if any filters are set, click “Clear all” first to download every row. The 30 days, 90 days, and All time buttons don’t change it. The report doesn’t include quiz scores, attempts, or time spent.
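As a minimal sketch of working with the download, the Python below lists who finished each course using the column names given in this answer. It assumes the file has a header row with those exact names and that “finished” means Completed or Badge earned. The function name and the sample rows are made up for illustration, with placeholders standing in for the timestamps.

```python
import csv
import io
from collections import defaultdict

# Assumption: both of these states count as having finished the course.
FINISHED_STATES = {"Completed", "Badge earned"}


def finishers_by_course(csv_file):
    """Hypothetical helper: map each course_slug to the learners who finished it."""
    finishers = defaultdict(set)
    for row in csv.DictReader(csv_file):
        if row["state"] in FINISHED_STATES:
            # Key on claude_account_id because learner_email can be empty.
            finishers[row["course_slug"]].add(row["claude_account_id"])
    return dict(finishers)


# Made-up rows; t1 to t4 are placeholders, not the real timestamp format.
SAMPLE = """\
claude_account_id,learner_email,course_slug,course_title,state,enrolled_at,completed_at,badge_issued_at
acct-1,a@example.com,course-x,Course X,Badge earned,t1,t2,t2
acct-2,,course-x,Course X,Completed,t1,t3,
acct-3,c@example.com,course-x,Course X,In progress,t1,,
acct-1,a@example.com,course-y,Course Y,Withdrawn,t4,,
"""

result = finishers_by_course(io.StringIO(SAMPLE))
print({slug: len(ids) for slug, ids in result.items()})  # {'course-x': 2}
```

To run it on a real download, pass a file opened with newline="" in place of the sample text. Counting Completed alongside Badge earned keeps learners whose badge was deleted in the total.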
Content and licensing
I want to partner with you to create content
Thanks for your interest. Anthropic isn’t taking on content partnerships right now because of the number of requests.
Can I license this content or host it internally for my company?
No, we don’t offer content licensing or provide courses to host internally. You’re welcome to link to Claude Academy courses from your own site or learning platform instead.
Learning through your company or Anthropic’s partner program
I take courses through my company, or on anthropic-partners.skilljar.com. Does the anthropic.skilljar.com shutdown affect me?
If you learn on anthropic-partners.skilljar.com, the training site for companies in Anthropic’s partner program, the shutdown doesn’t affect that site. If your company set you up on anthropic.skilljar.com, import your own history before it closes in early December (see “How do I bring my Skilljar progress over to Claude Academy?” above). Check with whoever runs your training program about anything else your company arranged there.