Use Claude Academy from Claude

Claude Academy is Anthropic’s free learning site for Claude. The Claude Academy connector lets Claude search Academy’s courses, tutorials, and use cases and read them for you in the conversation. It’s read-only, and you don’t need an account or sign-in.

What the connector does

The connector is a Model Context Protocol (MCP) server at https://academy.claude.com/mcp with four read-only tools. Ask for a course on a topic, browse what is available for a product, or open a tutorial and work through it with Claude. Every answer links back to academy.claude.com so you can continue on the site.

Search Claude Academy (search_academy)

Searches courses, lessons, tutorials, and use cases by keyword, optionally limited to one kind of content or one product. Returns ranked results with links and says which pages include video.

Get a Claude Academy item (get_content)

Reads one item by its Academy path or URL. Lessons, tutorials, and use cases come back in full; a course returns its summary, objectives, and ordered lesson list. A quiz or members-only lesson returns only its summary, objectives, and outline, so open it on the site for the rest. If a page includes video, the result says how many videos it has.
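These rules can be sketched as a small lookup. The function, its parameters, and the spelling of the kind values are hypothetical; it models the behavior described above and is not the server’s code. A quiz counts as a lesson here, as it does on this page.

```python
def parts_returned(kind, is_quiz=False, members_only=False):
    """Hypothetical model of which parts get_content returns for an item."""
    if kind == "course":
        return ["summary", "objectives", "lesson list"]
    # Quizzes and members-only lessons come back without their text.
    if kind == "lesson" and (is_quiz or members_only):
        return ["summary", "objectives", "outline"]
    if kind in ("lesson", "tutorial", "use case"):
        return ["full text"]
    raise ValueError(f"unknown kind: {kind}")


print(parts_returned("tutorial"))              # ['full text']
print(parts_returned("lesson", is_quiz=True))  # ['summary', 'objectives', 'outline']
```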

List Claude Academy content (list_content)

Lists everything published on Academy, optionally filtered by kind or product. Courses show their lesson count; individual lessons are listed only when you ask for kind=lesson (or through their course). Items with video show how many videos they have.
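The lesson rule is easy to miss, so here is a minimal sketch of the filtering. The function, the item fields, and the sample catalog are all hypothetical; only the kind=lesson behavior comes from the description above.

```python
def filter_listing(items, kind=None, product=None):
    """Hypothetical model of list_content filtering."""
    selected = []
    for item in items:
        # With no kind filter, lessons are left out of the listing.
        if kind is None and item["kind"] == "lesson":
            continue
        if kind is not None and item["kind"] != kind:
            continue
        if product is not None and item["product"] != product:
            continue
        selected.append(item)
    return selected


# Hypothetical sample data, not real Academy items.
CATALOG = [
    {"title": "Course A", "kind": "course", "product": "Claude Code"},
    {"title": "Lesson A1", "kind": "lesson", "product": "Claude Code"},
    {"title": "Tutorial B", "kind": "tutorial", "product": "Claude Cowork"},
]

print([i["title"] for i in filter_listing(CATALOG)])                 # ['Course A', 'Tutorial B']
print([i["title"] for i in filter_listing(CATALOG, kind="lesson")])  # ['Lesson A1']
```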

Show a Claude Academy item (show_content)

Shows you one course, lesson, tutorial, or use case. In apps that support it, the item appears as an interactive card in the conversation, where you can read it with its images. Picking a lesson on a course’s card usually opens the lesson in that card.

Most exercises run in the card when you use Claude on a computer, in a recent version of the desktop app or Chrome. What you type in an exercise clears when you change lessons or close the card. Where an exercise can’t run, the card links to it on the site.

Videos, quizzes, quick checks, and members-only lessons open outside the card. Apps that can’t show the card get the item’s text and link, as with get_content.

Content is English only; Academy’s translated pages aren’t searched. You can filter by kind (course, lesson, tutorial, use case) and by product (Claude, Claude Cowork, Claude Code, the Claude Platform, and the other products Academy covers).

How to add it

Claude on the web and desktop

  1. Open Customize → Connectors and choose Discover.
  2. Find Claude Academy and click Connect. There is no sign-in step, so it’s ready immediately.
  3. In a chat, open the tools menu and make sure Claude Academy is enabled.

On Team and Enterprise plans, an organization owner or admin may need to enable the connector for the organization first. If the connector is not in the directory yet, add it as a custom connector named “Claude Academy” with the URL https://academy.claude.com/mcp.

Claude Cowork

Cowork uses the same connectors as Claude on the web and desktop: connect it once under Customize → Connectors and it is available in Cowork sessions.

Claude Code

Run this command in your terminal:

claude mcp add --transport http claude-academy https://academy.claude.com/mcp

Then run /mcp inside Claude Code to confirm that the server shows as connected.
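If you manage Claude Code’s MCP servers in a project file instead, this sketch adds the same server to an existing configuration. It assumes the .mcp.json layout (an mcpServers object whose entries have type and url keys), which this page doesn’t describe, so check it against the Claude Code documentation. The add_academy helper is hypothetical.

```python
import json


def add_academy(config):
    """Hypothetical helper: return a copy of config with the Academy server added."""
    # Assumption: servers live under "mcpServers", each with "type" and "url".
    servers = dict(config.get("mcpServers", {}))
    servers["claude-academy"] = {
        "type": "http",
        "url": "https://academy.claude.com/mcp",
    }
    # Other top-level keys and other servers are kept as they were.
    return {**config, "mcpServers": servers}


# Start from an empty config and print the JSON to save.
print(json.dumps(add_academy({}), indent=2))
```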

Other MCP clients

The connector is a standard Streamable HTTP server. Opening https://academy.claude.com/mcp in a browser returns a ready-to-paste JSON configuration snippet.
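If you are writing your own client, this sketch builds a first request over Streamable HTTP: an HTTP POST carrying the MCP server/discover message, which asks a server for its supported protocol versions, capabilities, and identity. It follows MCP revision 2026-07-28. The client name and version are placeholders, and the helper is hypothetical. It builds the request without sending it.

```python
import json
import urllib.request

ENDPOINT = "https://academy.claude.com/mcp"
PROTOCOL_VERSION = "2026-07-28"


def discover_request(endpoint=ENDPOINT):
    """Hypothetical helper: build (but do not send) the MCP server/discover request."""
    message = {
        "jsonrpc": "2.0",
        "id": 1,
        "method": "server/discover",
        "params": {
            "_meta": {
                "io.modelcontextprotocol/protocolVersion": PROTOCOL_VERSION,
                # Hypothetical client name and version.
                "io.modelcontextprotocol/clientInfo": {
                    "name": "example-client",
                    "version": "0.1.0",
                },
                "io.modelcontextprotocol/clientCapabilities": {},
            },
        },
    }
    # No Authorization header: the connector needs no account or token.
    return urllib.request.Request(
        endpoint,
        data=json.dumps(message).encode("utf-8"),
        headers={
            "Content-Type": "application/json",
            # Streamable HTTP servers may reply with JSON or an event stream.
            "Accept": "application/json, text/event-stream",
            "MCP-Protocol-Version": PROTOCOL_VERSION,
            "Mcp-Method": "server/discover",
        },
        method="POST",
    )


request = discover_request()
print(request.get_method(), request.full_url)  # POST https://academy.claude.com/mcp
```

Pass the request to urllib.request.urlopen to send it, and check the response’s Content-Type before parsing. For anything beyond a quick test, use an MCP SDK.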

Try these prompts

  • “Search Claude Academy for courses about building MCP servers and give me the links.” (search_academy)
  • “List every Academy tutorial for Claude Cowork.” (list_content)
  • “Open the Academy tutorial at https://academy.claude.com/tutorials/creating-your-first-skill and walk me through it step by step.” (show_content)
  • “What does the Claude Code 101 course cover? Show me its lesson list.” (get_content)
  • “Which Academy courses are about AI fluency for educators?” (search_academy)

Troubleshooting

Claude Academy is not responding, or shows a connection error

The endpoint is exactly https://academy.claude.com/mcp (a trailing slash is fine). Opening it in a browser should show a short JSON configuration. If it does, the server is up and the problem is on the client side: check that the connector is enabled in the chat’s tools menu or, in Claude Code, run /mcp. If your network blocks academy.claude.com, ask your IT team to allow it.

Claude says it cannot find something that is on the site

Search covers English content only, and the index refreshes with each site release, so very new content can lag briefly. Try a broader keyword, or give Claude the page URL and ask it to read that page.

A lesson came back as an outline only

That lesson is either a quiz or members-only on the site, so the connector returns its summary, objectives, and outline but not its text. Follow the link to open it on academy.claude.com.

Claude gave me text or a link instead of a card

Not every app can show the card. Claude usually shows it when you ask for the item itself, for example “Show me that lesson,” and may ask for your permission first. Without the card, you still get the link, which opens the item on academy.claude.com.

“not_found” or “invalid_path” when opening a URL

To read an item, the connector needs either its path on academy.claude.com (for example /tutorials/…, /courses/…, or /use-cases/…) or its full URL starting with https://. A typo returns not_found. Check the link, or search first and use a result’s URL.
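This sketch checks a link’s shape before you hand it over. The helper is hypothetical and is not the server’s validation logic.

```python
from urllib.parse import urlsplit

HOST = "academy.claude.com"


def academy_path(link):
    """Hypothetical helper: reduce a path or https:// URL to an Academy path."""
    link = link.strip()
    if link.startswith("https://"):
        parts = urlsplit(link)
        if parts.hostname != HOST:
            raise ValueError(f"not an Academy URL: {link}")
        link = parts.path  # Drops any query string or fragment.
    if not link.startswith("/"):
        raise ValueError(f"unexpected path: {link}")
    return link


print(academy_path("https://academy.claude.com/tutorials/creating-your-first-skill"))
# /tutorials/creating-your-first-skill
```

A check like this catches a wrong host, but not a typo in the path. Only the server knows which items exist.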

My progress and completion badges are missing

The connector only reads public learning content. Sign in at academy.claude.com to see your progress and completion badges.

Privacy

The connector is anonymous: there’s no account, sign-in, or token, and it doesn’t know who you are or see your conversation. It receives only the search words or page path Claude sends for a tool call, and it returns public Academy content. Server logs record which tool was called, the filter values used, the Academy page that was read, the number of results or an error code, and the MCP client’s reported name and version. They never record the search text or who you are. Where search ranks by meaning, one of Anthropic’s service providers also processes the search words. See “What happens to what I type in search?”

The card also calls the connector itself, sending the page’s path and which images or exercise code it needs; the logs record those calls the same way. What you type in an exercise isn’t saved, and the card doesn’t send it to the connector or to Claude. When you open a lesson from inside the card, the card tells Claude which lesson is open. Sometimes, instead of opening the lesson, picking it writes a message from you asking Claude to teach it. In some apps, your browser loads the card’s images and fonts directly from academy.claude.com.

Anthropic’s Privacy Policy and Usage Policy apply.

Support

For questions or problems with the connector, use the support messenger in the corner of any Academy page, or start with the Claude Academy FAQ. Found a mistake in a course or tutorial Claude read to you? Send us the page and the snippet through the messenger, and we will route it to the content team.